---
name: alts-brief
description: >-
  Prepare a meeting-ready alternative-investments brief for a client, household, IRA, trust, or named account before a review: pulls the alts book from the alts platforms, iCapital, Addepar and CAIS (positions, NAV vs. commitment, called and unfunded amounts, contributions/distributions/subscriptions/redemptions, lockups, and the platform's own IRR/TVPI/DPI/RVPI) and sits it beside the liquid book and IPS target from the portfolio platform (Orion Connect, Addepar or Envestnet), then flags cash needed for capital calls, alts % vs. target, concentration, unfunded concentration, and stale as-of data. Cites the source platform on every figure. Does not recommend funds, forecast NAVs/IRRs, or simulate allocation changes. Triggers on "alts brief", "/alts-brief", "prep the [client]'s alts review", "what's going on with [client]'s PE/private investments", "how's [client] doing on their alts", or any request to review a household's alternative investment positions before a meeting.
---

# Alts Brief

Give an advisor a clear, meeting-ready read on a household's alternative investments: what's on platform, how it's tracking against their goals, and what needs attention — sitting alongside the liquid book so the advisor can see the whole household, not just the alts sleeve in isolation.

Handle client data the way @${CLAUDE_PLUGIN_ROOT}/partials/rules/client-data.md says.

## Inputs

Required: **client/household name**. Optional: an as-of/cutoff date if the advisor wants the "recent activity" portion of the brief anchored to a specific date rather than "latest available" (default: since the last brief, or trailing 12 months if this is the first one), and a specific fund or manager to focus on if they only want part of the book.

**Identity grain:** alts are frequently held at a level *below* the household — an IRA, a trust, a single person, or one named account. Take the advisor's grain literally: "the Harrington IRA," "the Whitmore Trust," "Robert Harrington," or "the Northgate account" each mean that entity, not the whole household. Don't silently widen a named account up to its household, and don't narrow a household down to one account.

**Disambiguation rule:** never proceed on a name match alone, the same as every other skill in this plugin — if more than one client, household, or account matches the name, show the candidates and ask which one before building anything on it. This skill reads no CRM, so the matching happens in the reads: dispatch them on the name and grain as the advisor gave them, and a read that finds several candidates or a different household returns `IDENTITY MISMATCH` with what it saw — that is when you show the candidates and ask. Never call a platform's tools yourself to check the name first: that call is a read, and reads are dispatched (Data Gathering below). Where no read matched the name — nothing connected, or nothing found — say in the brief that the name and grain are as the advisor gave them.

Once you have the name and grain, **pull the alts book and the liquid/IPS picture in parallel** (Steps 1 and 2) — one missing source degrades only its own section, never the other. Before starting, tell the advisor what you're gathering and why, so a slow multi-source pull doesn't look like a silent hang. And once the client and grain are known, don't ask "should I start?" — narrate what you're doing and go; the approval gates here are the format conversion at the end and the /compliance recommendation, not permission to begin.

## Data Gathering — Steps 1 and 2 run at the same time

Steps 1 and 2 read different systems and share no state. **Dispatch them as `claude-for-financial-advisors:source-extract` reads, one per platform, in a single message**: one `Agent(claude-for-financial-advisors:source-extract)` call per read, all in the same response, each in the foreground (`run_in_background: false`) so every block comes back as its call's result inside this turn. The reads are iCapital, Addepar and CAIS for the alts book (Step 1) and Orion Connect and Envestnet for the liquid book (Step 2), with Step 2's fields added to Addepar's read because it serves both steps. The five go out every time, whatever you expect a platform to hold, with one exception: when your tool search finds tools for more than one of the liquid-book platforms, their Step 2 reads wait on the book-of-record question below, and every other read still goes in the first message.

**Writing each dispatch is where you look for its platform's tools**: take their names from your own tool list, or, where they aren't there, from a `ToolSearch` by the platform's own name. Put every name you found into that dispatch exactly as written (the full name, never a prefix you guessed and never the platform's name in a tool's place), because a read calls only the tools you name, by exactly the names you give.

**Asking a platform's assistant is a read.** A question put to a platform's own assistant reads that platform, even where the platform keeps the question in the advisor's own history, so it is never a reason to leave the platform unread. A dispatch hands its read every tool you found for its platform, never a shorter list and never a note to avoid one, and a read you finish inline works from the same list: which of them a read calls is for the read's own instructions and the platform's provider file to decide.

Where you found no tools for a platform (not in your list, nothing from the search, or no `ToolSearch` offered in this session), its dispatch says so in their place and names no status for the read to return: the read's own contract decides that, and the brief reports what it returned. The search decides what each read is handed, never whether it is dispatched (only the advisor's book-of-record answer below holds a read back), and it never stands in for a read's return: what the brief says about a platform comes from its read (below). Run the search yourself, never through a general-purpose helper. Hand each read the household identity as you have it, the one system that subagent is to query, the tool names you found for it or that you found none, the field schema under its step heading, and the window its step states for that read.

**An alts platform the advisor asks you to read beyond those five** gets its own read the same way: one more `source-extract` dispatch in that same message, handed Step 1's schema and the tool names you found for it, and never read by you instead. Everything below about a read covers it, and Step 6's Sources line names it.
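
The dispatch rules above can be sketched as a small planning function that shows which reads go out in the first message. `Dispatch`, `first_message` and the tool names are hypothetical, not the real `Agent` arguments. When tools are found for more than one liquid platform, every Step 2 read is held back until the advisor names the book of record.

```python
from dataclasses import dataclass

ALTS = ("iCapital", "Addepar", "CAIS")              # Step 1 platforms
LIQUID = ("Orion Connect", "Envestnet", "Addepar")  # Step 2 platforms


@dataclass(frozen=True)
class Dispatch:  # hypothetical shape, for illustration only
    platform: str
    steps: tuple  # which step schemas this read carries
    tools: tuple  # empty means the dispatch says no tools were found


def first_message(found, extra_alts=()):
    """found maps a platform name to the exact tool names found for it."""
    liquid_with_tools = [p for p in LIQUID if found.get(p)]
    # No Step 2 read goes out before the book-of-record question is answered.
    held = set(LIQUID) if len(liquid_with_tools) > 1 else set()

    plan = []
    # dict.fromkeys removes the duplicate Addepar entry and keeps order.
    for platform in dict.fromkeys(ALTS + LIQUID + tuple(extra_alts)):
        steps = []
        if platform in ALTS or platform in extra_alts:
            steps.append(1)
        if platform in LIQUID and platform not in held:
            steps.append(2)
        if steps:  # finding no tools never removes a dispatch
            plan.append(Dispatch(platform, tuple(steps), tuple(found.get(platform, ()))))
    return plan
```

With no tools found at all, the plan still holds all five reads, and Addepar's carries both schemas.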

Each returns a filled schema block. They do not summarize, flag, or size anything against the IPS target — Steps 3 and 4 are yours, and they need the raw figures, not a subagent's read of them. **A platform's part of the brief is written from its read's block** — its figures, each with any qualifier the source states on it (an estimate, "approximately", a range, positions valued as of different dates), its `NOTHING FOUND` line and its "— pending" cells alike — or from your own inline read where Finish every read below sends you there. There is no third source: a platform with neither has not been read, and your own tool search is not a read.

**Finish every read in this turn.** A read whose dispatch errors, is refused because the concurrent-subagent limit is reached, returns `CANNOT CALL`, or hasn't come back by the time you would otherwise end your turn is yours to do inline (the same platform, the tools you found for it, the same schema), and its result goes into the brief exactly as a returned block would. Those four cases are the only times you call a platform's tools yourself before the brief is written. Each is something a dispatch did, so a platform you haven't dispatched has nothing to finish: never read one inline in place of its dispatch, ahead of it, or to check the name. A read you finish inline follows the plugin's provider file for its platform where there is one, as its dispatched read would: before your first call, list `${CLAUDE_PLUGIN_ROOT}/providers/`, and if it holds a folder named for that platform, read every file in it and follow it for the whole read.

When a read you finish inline is of a source that answers in prose, read it as its dispatched read would:
- Ask one question naming every field.
- If the answer leaves fields out and returned a session or conversation id, ask once more on that id, naming only those fields; with no id, ask nothing more.
- Never ask in a new conversation, never two questions at once in one conversation, and never a second follow-up, so a field still unstated is not available.
- Fill a field only from a figure the source labels as that field. For a field it does not hold, quote its own words, and never turn them into a figure.
- Where the provider file differs from these rules on how to word a question, how many calls a conversation takes, or a reply an answer needs, follow the provider file; it never changes which household you read.

Never end your turn with a read outstanding: a slower brief is the fallback, a half-built one never is. An `IDENTITY MISMATCH` is not outstanding (it is the question below), nor is a Step 2 read waiting on the book-of-record question below, which hasn't been dispatched. No failure here is fixed by dispatching the same read again.
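
The one-question, one-follow-up rule for prose sources can be sketched as follows. `ask` and `PlatformError` are hypothetical stand-ins for a platform's assistant tool and its failure, and the sketch assumes no provider file overrides the call count.

```python
class PlatformError(Exception):
    """Hypothetical error raised when a platform call fails."""


def read_prose_source(fields, ask):
    """ask(fields, session_id) is assumed to return (labeled_figures, session_id)."""
    answer, session_id = ask(list(fields), None)  # one question naming every field
    missing = [f for f in fields if f not in answer]

    # At most one follow-up, on the same conversation, naming only the gaps.
    if missing and session_id is not None:
        try:
            follow_up, _ = ask(missing, session_id)
        except PlatformError:
            follow_up = {}  # the first answer already left these fields unstated
        answer = {**answer, **{f: follow_up[f] for f in missing if f in follow_up}}

    return {f: answer.get(f, "not available") for f in fields}
```

A failed follow-up leaves the field "not available" rather than pending, because the first answer already came back without it (Step 3).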

**Identity stays with you.** `claude-for-financial-advisors:source-extract` never resolves a household: if it returns `IDENTITY MISMATCH`, show the advisor the candidates, confirm, and re-dispatch. The other statuses are handled as follows:
- A `NOT CONNECTED` return is the Connector Placeholder Convention case when every read for its step returned it (Steps 1 and 2). The subagent won't offer the manual fallback, because it isn't in the conversation. You do.
- A `NOT CONNECTED` return that comes back beside a read for its step that answered is not that case: the brief is built from what answered, with no placeholder sentence and no pending row for that platform, since nothing says the household holds anything there. Its Sources entry gives its status, and For the advisor (Step 6) asks whether the household holds anything there, offering to add it from an upload or a paste.
- A `NOTHING FOUND` return is neither: the platform was reached, searched, and holds nothing for this household. That is the empty result Step 3 describes, written with the search the read reports, never a "— pending" row, which says the data is still to come, and never a candidate question, which says it found someone else.
- A `PARTIAL` return is used as far as it goes: the fields it filled go in as returned, and each field it did not is "— pending [source]", naming the platform and the reason the read gives. Never re-read to fill it, because a read stops at `PARTIAL` only where going on would take a write, which no read in this skill makes, or where every call it made returned an error, which a second read would only meet again.
- A read where some calls were answered and others returned an error comes back `OK`, and its fields are marked as Step 3 says.

Asking which system to trust is yours too, under the Ask-Once, Then Route Convention. The alts book is a defined route, not a question: every alts read goes out, and Step 1 says which figure the brief uses and labels each with its platform.

The liquid book is not: **if your tool search found tools for more than one of Orion Connect, Envestnet and Addepar**, each could answer Step 2 for this household, so the order is fixed. **The alts reads identify the household first** (an `IDENTITY MISMATCH` from any of them is settled before anything else), **then ask the advisor once which is the book of record for the household's liquid book and IPS target, then dispatch Step 2's read to that platform only.** While the question is open, Addepar's first read carries Step 1's fields only; if they name Addepar, its Step 2 fields go in a second read to it. A liquid platform they didn't name is not read for Step 2 (Addepar still gets its Step 1 read, and its Sources entry gives that read's status and says its liquid book wasn't read).

If no alts read identified the household, don't read a liquid platform to find it: ask with the name as the advisor gave it, and the read you dispatch to the platform they name settles identity the usual way. The question comes when the alts reads return, whatever they returned (a match, `NOTHING FOUND`, or a failure), before any Step 2 read goes out. "It isn't in this one, so let me check the other" is exactly the read this rule forbids: which platform holds the liquid book is the advisor's to tell you, not yours to find out by reading. Never guess, and never merge two platforms' liquid figures.

When they answer, offer to save the choice so they aren't asked again next session. The offer opens the reply that takes their answer, before your first read to the platform they named, even when their answer also hands you a different name to search: they paste *"For the [household] household, treat [system] as the book of record for the liquid book and IPS target. Don't ask me to choose again for this household."* into **Settings → General → Instructions for Claude**. Claude can't write those settings, so never offer to save it yourself or say you have.

This check isn't one-time: a source the advisor mentions mid-gathering counts too, so ask again before merging it in. And if two systems were pulled anyway and return the same household at figures apart by orders of magnitude, follow the Magnitude-Conflict Convention: name the conflict, and exclude the outlier's figures from every table and total rather than quoting them as evidence.
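
A minimal sketch of how each returned status is routed, assuming the statuses of all reads for one step are in hand. The status strings are the ones named above; `route` and the action labels are hypothetical.

```python
# Hypothetical action labels, one per status that routes the same way every time.
FIXED_ROUTES = {
    "OK": "use block",
    "PARTIAL": "use filled fields, mark the rest pending",
    "NOTHING FOUND": "report empty result with the search",
    "IDENTITY MISMATCH": "show candidates, confirm, re-dispatch",
    "CANNOT CALL": "finish inline",
}


def route(platform, step_statuses):
    """step_statuses maps each platform read for this step to its status."""
    status = step_statuses[platform]
    if status == "NOT CONNECTED":
        # The placeholder applies only when the whole step came back unconnected.
        if all(s == "NOT CONNECTED" for s in step_statuses.values()):
            return "connector placeholder and manual fallback"
        return "sources entry and advisor question, no pending row"
    return FIXED_ROUTES[status]
```

`NOT CONNECTED` is the only status whose handling depends on its siblings, which is why the function takes the whole step rather than one read.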

## Step 1: Alts Book — the alts platforms (iCapital, Addepar or CAIS)

Alts can come from any of these platforms, and some households hold funds on more than one, so the Step 1 reads go to every one (see Data Gathering above): each that returns data is used, and every one returning `NOT CONNECTED` is the Convention case at the end of this step. Don't guess at a tool-name prefix like `mcp__icapital__*`; real connector tool names use opaque, unpredictable prefixes, which is why you take them from your own tool list or a search by the platform's name (Data Gathering above) and hand them to the read.

**Look for the tools before you trust the registry.** `ToolSearch` by the system's own name is where you look when a platform's tools aren't in your own list: the names that come back are the ones you hand its read, and if none do, its dispatch says so — whether the platform is connected is what that read returns. `ListConnectors` can answer "No installed connectors found" even in a session with several live, working connectors, and in some clients it renders a user-facing card rather than returning data at all. So it explains a gap, it never establishes one, and an empty result means **unknown**, never "nothing is connected". When it does return entries, read `enabledInChat`, not `connected`: `connected: true` with `enabledInChat: false` is authenticated but switched off for this chat, so tell the advisor they can enable it here rather than reporting it as unconnected; a missing or `null` `connected` is unknown, not disconnected.
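
One way to read a registry entry under this rule is sketched here. The field names `connected` and `enabledInChat` come from the paragraph above; representing an entry as a dict, the `explain_gap` helper and its return strings are assumptions.

```python
def explain_gap(entry):
    """Explain a missing platform from one registry entry (hypothetical helper).

    entry is assumed to be a dict, or None when the registry returned nothing.
    The result only explains a gap; the read's own status establishes it.
    """
    if entry is None:
        return "unknown"  # an empty registry result proves nothing
    enabled = entry.get("enabledInChat")
    connected = entry.get("connected")  # a missing key and null both read as None
    if enabled is True:
        return "enabled in this chat"
    if connected is True and enabled is False:
        return "authenticated but switched off for this chat"
    if connected is False:
        return "registry lists it as not connected"
    return "unknown"
```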

- **iCapital** — the alts platform book: positions, valuations, cash flow, and iCapital-computed performance metrics.
- **Addepar** — publics and privates in one view, with lookthrough into the underlying holdings of private funds. Addepar names the funds it holds and classifies them by strategy and vintage year, and it is the path for capital calls, cash coverage, and reconciliation (see Step 2). Commitment and unfunded figures may come back empty here — take those from another alts platform that returns them, or mark the cells as Step 3 says, rather than reporting a zero as though the household had no commitment.
- **CAIS** — the alts platform book for funds held through CAIS.

Where more than one platform returns data, **label each figure with the platform it came from** rather than merging them into one undifferentiated list — the advisor needs to know which system to open to act on a row, and the platforms are not reconciled to each other. **No alts platform outranks another**, so for a fund more than one of them reports, which figure the brief uses is settled field by field, in this order, and never by which platform gave it:

1. **A field only one platform returns** comes from that platform, and the brief says so ("vintage year per Addepar"). A platform that answered without the field, or returned it empty, is not a figure to set against the other's.
2. **Figures at different as-of dates** are lag: the one with the latest as-of date is used, and every one is shown with its platform and date (the as-of comparison below).
3. **Figures that agree at the same as-of date**, or facts with no as-of date of their own that agree, such as a lockup end, are one figure, written once and labeled with every platform that gave it, so the advisor can see each system holds it. Where a NAV agrees only because one platform rounds it, show each as its platform gave it, and use the unrounded one.
4. **Figures that disagree at the same as-of date**, or facts with no as-of date of their own that disagree, are a genuine conflict (the as-of comparison below): the brief picks neither, and stops there. Ask the advisor which is right as a blocking question before the brief is finalized, never as one of the For the advisor questions the brief is written around (Step 6). A brief written before they answer says it is a draft, with the conflict open.

Never present a figure from one platform as though it came from another. (This is a defined route under the Ask-Once, Then Route Convention, not a question for the advisor: the platforms aren't reconciled to each other, so labeling each preserves information a single pick would lose.) Of the four, only the last stops the brief for the advisor. An export the advisor hands over follows the same order, its figures labeled as that platform's export ("per the Addepar export"), not as a read: the platform's Sources entry still gives what its read returned.
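
The four cases can be sketched for a single field of a single fund. `Figure` and `resolve` are hypothetical. The sketch compares values by exact equality, leaving out the NAV rounding allowance, and assumes a disagreement at any shared as-of date counts as a conflict even when a third platform has a later figure.

```python
from dataclasses import dataclass
from datetime import date
from typing import Optional


@dataclass(frozen=True)
class Figure:  # hypothetical record for one platform's answer
    platform: str
    value: object                 # None: answered without the field, or empty
    as_of: Optional[date] = None  # None: a fact with no as-of date of its own


def resolve(figures):
    """Return (case, value used, platforms behind the value used)."""
    filled = [f for f in figures if f.value is not None]
    if not filled:
        return "no figure", None, []
    if len(filled) == 1:
        return "single source", filled[0].value, [filled[0].platform]

    by_date = {}
    for f in filled:
        by_date.setdefault(f.as_of, []).append(f)

    # Assumption: any same-date disagreement blocks the brief; nothing is picked.
    if any(len({f.value for f in group}) > 1 for group in by_date.values()):
        return "conflict", None, []

    latest = max(by_date, key=lambda d: d or date.min)  # undated sorts earliest
    used = by_date[latest]
    case = "lag" if len(by_date) > 1 else "agree"
    return case, used[0].value, [f.platform for f in used]
```

Platform names appear only as labels in the result and never in a comparison, which is how no platform outranks another.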

**Two sources' figures share a row only when they are the same fund**, and that is settled before anything is merged: a wrong merge puts one fund's figures under another's name. They are the same fund when the names match once case, spacing and punctuation are set aside, with the same fund number or series, and the same share class or none stated by either, whether the class is a column or part of the name. A pair that meets this is one fund, settled by this rule rather than by the advisor: don't ask them to confirm it, in For the advisor (Step 6) or anywhere else. Figures that agree across the two are what one fund on two sources looks like, never a reason to ask whether one source repeats the other.

Names that would match but for one of those are unresolved: Fund V beside Fund VI, Class A beside Class I or beside no class at all, or a legal suffix only one carries. So is a position one source gives only as an identifier that no source ties to a name. A source can confuse similar names, so a difference like that proves neither one fund nor two. An unresolved pair keeps two rows, each source's figures under its own name, and For the advisor (Step 6) asks whether they are the same fund.

Until they answer, both rows count, so every total and flag (Step 4) that counts both names the pair and says what it would be if they are one fund, counted once by the order above: a total that counts one fund twice without saying so overstates the book. Where their figures differ at one as-of date, it says instead that as one fund they would be a conflict (the order's fourth case) and that no single figure stands until the advisor says which is right; the question that asks whether they are the same fund then also asks which figure is right if they are. Names that differ beyond that are different funds, and nothing is asked. This holds for any two sources, whether reads or an export the advisor hands over.
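
A rough sketch of the name comparison. The suffix list, the series pattern and the helper names are assumptions, and the fund names in the usage note are invented. It treats a pair whose base names match but which differ in only one of series, class or a legal suffix only one carries as unresolved, and it leaves out identifier-only positions.

```python
import re

LEGAL_SUFFIXES = {"lp", "llc", "ltd"}  # assumed list, not exhaustive
SERIES = re.compile(r"[ivx]+|\d+")     # assumed pattern for a fund number


def name_parts(name, share_class=None):
    """Split a fund name into (base, series, class, suffix)."""
    # Dropping periods first turns "L.P." into one token, "lp".
    tokens = re.findall(r"[a-z0-9]+", name.lower().replace(".", ""))
    cls = (share_class or "").lower().replace("class", "").strip() or None
    if "class" in tokens[:-1]:  # class written as part of the name
        i = tokens.index("class")
        cls = tokens[i + 1]
        del tokens[i:i + 2]
    suffix = tokens.pop() if tokens and tokens[-1] in LEGAL_SUFFIXES else None
    series = tokens.pop() if tokens and SERIES.fullmatch(tokens[-1]) else None
    return "".join(tokens), series, cls, suffix  # join ignores spacing


def compare_funds(a, b):
    """a and b are name_parts results."""
    if a[0] != b[0]:
        return "different"  # two rows, nothing asked
    if a == b:
        return "same"       # one row, nothing asked
    differing = sum(x != y for x, y in zip(a[1:], b[1:]))
    if differing > 1 or (a[3] and b[3] and a[3] != b[3]):
        return "different"  # differs beyond one of those: nothing asked
    return "unresolved"     # two rows, ask the advisor
```

For example, "Example Growth Fund V, L.P." beside "example growth fund v lp" compares as the same fund, while "Example Growth Fund V" beside "Example Growth Fund VI" is unresolved.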

**When two sources report the same fund, compare their figures only at the same as-of date.** This holds for any two sources, whether reads or an export the advisor hands over. Different as-of dates are lag, not a conflict: alts NAVs are marked on each platform's own schedule, so one platform is often a quarter behind another. Show each figure, labeled with its platform and its own as-of date, and don't ask the advisor to choose between them. The fund is still one position: count it once in every total and flag, using the figure with the latest as-of date, and say which one you used. The older figure is shown and feeds no total and no flag, the stale as-of flag included (Step 4). Which figure counts is settled by this rule, not a choice you made, so don't ask the advisor to confirm it, in the For the advisor section (Step 6) or anywhere else.

At the same as-of date the sources must agree (commitment and called-to-date exactly, NAV to rounding), and so must any fact that carries no as-of date of its own, such as a lockup end or a call's due date. A disagreement beyond that is a genuine conflict, and labeling both isn't enough: stop and surface it to the advisor as a blocking question before the brief is finalized, never resolving it yourself by picking one. Lag never explains figures apart by orders of magnitude, whatever their dates; that is the Magnitude-Conflict Convention (Data Gathering above).
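
A minimal sketch of the agreement test and the count-once rule. The helper names are hypothetical, and the sketch assumes you know the unit the coarser platform rounds its NAV to (for example the nearest thousand).

```python
from datetime import date
from decimal import Decimal


def agrees(field, a, b, nav_rounding=Decimal("1")):
    """Compare two figures that share an as-of date (hypothetical helper)."""
    if field == "nav":
        # Rounding to a unit moves a value by at most half that unit.
        return abs(a - b) <= nav_rounding / 2
    return a == b  # commitment, called-to-date and undated facts match exactly


def counted(reports):
    """Pick the one (platform, value, as_of) report that feeds totals and flags.

    Assumes distinct as-of dates; same-date pairs go through agrees() instead.
    """
    return max(reports, key=lambda report: report[2])


# Illustrative figures only: two platforms a quarter apart.
example = [
    ("Addepar", Decimal("980000"), date(2024, 3, 31)),
    ("iCapital", Decimal("1010000"), date(2024, 6, 30)),
]
```

The rounding unit is passed in rather than inferred from trailing zeros, because a round-looking NAV such as 1,000,000 would otherwise imply a tolerance wide enough to hide a real conflict.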

Query the connected platform(s) for the client's alternative investment positions. Every commitment, NAV, call, distribution, fund name and metric comes from a read's return, a fund document, or the advisor — never from a guess, a prior brief, or knowledge of the manager:
- Fund/product name, manager, strategy (PE, private credit, real estate, hedge fund, etc.), and structure (drawdown commitment vs. evergreen/interval fund) — Addepar returns fund name, strategy and vintage; iCapital may return none of it, in which case take it from the advisor, an uploaded statement, or a document in the firm's document store rather than inferring it
- Commitment amount, called-to-date, and NAV, with the as-of date for each
- Unfunded commitment remaining
- Recent activity: capital calls and distributions in the lookback window (default: since the last brief, or trailing 12 months if this is the first one). When it's unclear which applies, use trailing 12 months, say so where the activity is reported, and ask in the brief's close (Step 6) — don't hold the brief for the answer.
- Lockup/liquidity terms (lockup end date, redemption windows/gates, or "committed capital, no redemption" for drawdown funds) — these usually live in the fund's own documents rather than in a platform field, so expect to source them from a document in the firm's document store, an uploaded statement, or the advisor. Never assume a standard lockup for the structure, and mark the cell as Step 3 says: "not available" with the platform's own words where a read answered without them, and "— pending [source]" where nothing has answered for them yet or an error kept them from a read
- Cash-flow detail per position: contributions, distributions, subscriptions, redemptions, and remaining unfunded commitment. Note which fund holds the largest share of the remaining unfunded — that's the one most likely to generate the next call.

  Classify each transaction by its **type**, not by whether its amount is positive or negative — signs are not a reliable indicator of direction here. And sort by trade date yourself before calling anything "recent": activity may arrive ordered by when it was last edited.
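
The transaction handling above can be sketched as follows. The dict keys, the type spellings and the direction labels are assumptions, since each platform names these in its own way.

```python
from datetime import date

# Assumed type names; direction comes from the type, never from the sign.
DIRECTION = {
    "capital call": "to fund",
    "contribution": "to fund",
    "subscription": "to fund",
    "distribution": "to investor",
    "redemption": "to investor",
}


def recent_activity(transactions, start: date, end: date):
    """Return in-window transactions, newest trade date first."""
    in_window = [t for t in transactions if start <= t["trade_date"] <= end]
    # Re-sort here: the platform may order rows by last edit instead.
    in_window.sort(key=lambda t: t["trade_date"], reverse=True)
    return [
        # The amount is kept as reported; an unknown type is not guessed at.
        {**t, "direction": DIRECTION.get(t["type"].lower(), "unclassified")}
        for t in in_window
    ]
```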

**This read is time-bounded in parts**, so the dispatch tells its extractor the window for each part as well as the schema: recent activity covers the lookback window, ending at the advisor's cutoff date if they gave one (Inputs); commitment, called-to-date, paid-in, unfunded, each position's cumulative cash flows and the platform's performance metrics are inception-to-date; NAV is the latest the platform reports.
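
A small sketch of the windows a Step 1 dispatch carries. `step1_windows` and its keys are hypothetical, and it assumes the trailing 12 months are counted back from the cutoff date when the advisor gave one.

```python
from datetime import date


def step1_windows(today, cutoff=None, last_brief=None):
    """Return the window for each part of the Step 1 read (hypothetical helper)."""
    end = cutoff or today
    if last_brief is not None:
        start = last_brief  # since the last brief
    else:
        try:
            start = end.replace(year=end.year - 1)  # trailing 12 months
        except ValueError:  # end is February 29 and the prior year has none
            start = end.replace(year=end.year - 1, day=28)
    return {
        "recent_activity": (start, end),
        "cumulative_figures": "inception-to-date",
        "performance_metrics": "inception-to-date",
        "nav": "latest reported",
    }
```

Only recent activity moves with the cutoff; the cumulative figures and NAV ignore it.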

### Performance metrics — pass through, never recalculate

Report performance metrics **as the alts platform computed them** — IRR, TVPI, DPI, RVPI. Narrate and rank them (best and worst, early vs. mature); never recompute one, never derive one the platform didn't return, and cite the platform on the numbers.

- A metric the platform answered without is **"not available"** (one an error kept from the read is pending, Step 3) — not a guess, not a dash implying zero, and never a different metric substituted in. MOIC and TWR are commonly asked for and commonly absent; say so rather than offering TVPI in their place.
- **Returns are inception-to-date.** There is no per-quarter IRR to report, so don't compute one from period figures.
- **Check whether IRR arrives as a decimal fraction** before display, and flag an implausibly large result as reflecting an early or unusual cost basis rather than presenting it as a return the advisor can explain.
- **Say whether figures are net or gross**, and don't mix the two in one comparison.
- **Report commitment, called, and unfunded as three separate figures.** Don't derive a "% funded" from them or reconcile them against each other — they're reported independently and aren't meant to tie, and dividing them can produce a figure over 100%. If a platform reports a paid-in percentage itself, use that and cite it; otherwise leave it out rather than calculating one. Same for two different value figures on one position: show one, say which.
- **Lifetime figures need lifetime windows.** On some platforms, columns like called-to-date, paid-in, and total commitment are computed over the query window — a trailing-12-month pull can understate called-to-date or return commitments as zero. Pull cumulative figures with an inception-wide window, prefer a field that stores the lifetime total over one computed across a window, and when two sources both carry the figure, cross-check them and surface a disagreement rather than picking one silently. State the window behind any windowed figure.
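
A minimal sketch of pass-through display for one fund whose read answered without errors. `show_metrics`, the display precision and the 100% threshold for an implausible IRR are assumptions, and `irr_is_fraction` stands for a check you have already made for that platform.

```python
METRICS = ("IRR", "TVPI", "DPI", "RVPI")
IMPLAUSIBLE_IRR_PCT = 100.0  # assumed threshold, not a platform rule


def show_metrics(reported, irr_is_fraction):
    """Format the metrics a platform returned; derive nothing it did not."""
    cells, notes = {}, []
    for name in METRICS:
        value = reported.get(name)
        if value is None:
            # Never filled from other metrics, e.g. TVPI from DPI plus RVPI.
            cells[name] = "not available"
        elif name == "IRR":
            pct = value * 100 if irr_is_fraction else value  # unit change only
            cells[name] = f"{pct:.1f}%"
            if abs(pct) > IMPLAUSIBLE_IRR_PCT:
                notes.append("IRR may reflect an early or unusual cost basis")
        else:
            cells[name] = f"{value:.2f}x"
    return cells, notes
```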

> **Connector Placeholder Convention:** if every alts read (iCapital, Addepar and CAIS) returns `NOT CONNECTED`, say: *"This is where I'd make a call out to [platform] to pull [client]'s alts positions once that connector is available."* Then offer the fallback: the advisor can upload a statement/export (PDF/CSV) or paste position details. Don't wait for it — write the brief now (Step 6): the position table carries one row of "— pending [source]" cells in place of the positions you couldn't pull (never an invented fund or figure), each flag is named with what it's missing, and the questions you owe the advisor sit in the close *after* the file exists. A brief that is all pending rows is still the deliverable; a question with no brief behind it is a stall. Anything the advisor provides afterwards is a fresh pass over the same brief.

## Step 2: Liquid Book & IPS Target — the portfolio platform (Orion Connect, Addepar or Envestnet)

Pull the rest of the household picture so alts can be sized in context:
- Total liquid/investable assets and current cash balance
- IPS or model target allocation to alternatives (%) — **check the connected platform for it first.** If a platform exposes target allocations or IPS bands, use them and cite the platform. Not every platform surfaces targets even when it holds them, so if nothing comes back, ask the advisor for the target or accept a pasted IPS — and say which of the two the number came from, since a target the advisor supplied from memory carries different weight than one read from the system of record.
- Household AUM for sizing alts against the total. If the connected platform reports allocation or exposure percentages itself, use those and cite them rather than summing an alts NAV onto a liquid balance by hand — the two may be valued as of different dates, and a platform-computed percentage is the defensible number. If you do have to combine figures, whether an alts NAV onto a liquid balance or one fund's NAV onto another's for an alts total, say which values and as-of dates you combined, and present the result as approximate. Where those dates differ, call it an estimate valued as of different dates, never a value at one date.
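
The sizing preference in the last item can be sketched like this. `alts_share` and its return keys are hypothetical, and the hand-combined path assumes the liquid balance does not already include the alts positions.

```python
def alts_share(platform_pct, alts, liquid):
    """Alts as a percentage of the household (hypothetical helper).

    platform_pct: (platform, percent) if a platform computed it, else None.
    alts: list of (name, value, as_of); liquid: one (name, value, as_of).
    """
    if platform_pct is not None:
        platform, pct = platform_pct
        return {"pct": pct, "label": f"per {platform}", "combined": []}

    parts = list(alts) + [liquid]
    alts_total = sum(value for _, value, _ in alts)
    household = sum(value for _, value, _ in parts)  # assumes no overlap
    dates = {as_of for _, _, as_of in parts}
    label = "approximate" if len(dates) == 1 else "estimate valued as of different dates"
    # Return the inputs so the brief can say which values and dates were combined.
    return {"pct": round(100 * alts_total / household, 1), "label": label, "combined": parts}
```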

Follow the same **Connector Placeholder Convention** as Step 1 — if the reads for all three return `NOT CONNECTED`, fail gracefully: say so, then offer the manual fallback (paste, upload, or skip) and continue to the brief with the liquid/IPS figures marked "— pending [source]".

**A portfolio system that runs reports but returns no holdings** is handled the way @${CLAUDE_PLUGIN_ROOT}/partials/rules/report-only-systems.md says. In this brief its read supplies at most the household's current value, so cash and the IPS target are "not available" from it (Step 3), and For the advisor (Step 6) asks the advisor for both.

**When Addepar is connected**, it answers the capital-call and cash questions directly, and these feed the flags in Step 4:
- **Upcoming capital activity** — future-dated calls by fund and date, returned alongside the household's cash balances so coverage is assessed against real cash rather than an estimate. Forward-looking only: it does not return calls that already happened.
- **Private-fund cash movements** — recent calls, contributions and distributions matched against actual cash-account activity, which answers "did that call clear?" rather than only "was it announced?" Use the platform's own matches; report an unmatched item as unmatched rather than pairing it yourself.

A call that is upcoming has not cleared — never describe it as funded, and never subtract it from the cash balance the brief reports: that balance is the figure the platform returned. Weighing upcoming calls against that cash is Step 4's first flag, and that is where the comparison is made.

**This read is time-bounded in parts**, so the dispatch tells its extractor the window for each part as well as the schema: the balances, the IPS target and household AUM are the latest the platform reports; the private-fund cash movements cover Step 1's lookback window, ending at the advisor's cutoff date if they gave one (Inputs); and the upcoming capital activity is every future-dated call the platform returns, never cut to the lookback.
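
A sketch of how the cash balance, past movements and upcoming calls stay separate. `step2_view`, the dict keys and the status labels are assumptions rather than Addepar's field names.

```python
def step2_view(cash, movements, upcoming, start, end):
    """Assemble the cash picture without netting anything (hypothetical helper)."""
    return {
        # Reported as the platform returned it; upcoming calls are not subtracted.
        "cash": cash,
        # Past movements are cut to the lookback; matches are the platform's own.
        "movements": [
            {**m, "status": "matched" if m["platform_match"] else "unmatched"}
            for m in movements
            if start <= m["date"] <= end
        ],
        # Every future-dated call is kept, whatever the lookback window is.
        "upcoming": [
            {**c, "status": "upcoming"}
            for c in sorted(upcoming, key=lambda c: c["due"])
        ],
    }
```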

**Documents, if the firm's document store is connected.** Find its tools the same way you found the platforms' — your own tool list, or `ToolSearch` by the product's own name (for example @${CLAUDE_PLUGIN_ROOT}/partials/connectors/storage-examples.md) — and if they come back, offer to search it for the household's fund documents — capital call notices, subscription agreements, K-1s, quarterly letters — which often carry terms and dates the platforms don't expose. This is additive: if no document store is connected, or a search finds nothing, say so in one line and continue. Never block or delay the brief on document search.

## Step 3: Assemble the Position Table

| Fund | Manager/Strategy | Commitment | Called-to-Date | NAV | Unfunded | Recent Activity | Lockup/Liquidity | As-of Date |
|------|------------------|-----------|-----------------|-----|----------|-----------------|-------------------|-----------|

One row per position. A fund that more than one source reports, whether through reads or an export the advisor hands over, is still one row, with its cells filled as Step 1 directs:

- Where the sources fill a cell at different as-of dates, the cell carries each figure with its source and its own as-of date.
- Where they agree on a figure at the same as-of date, it is written once, with every source that gave it. The exception is a NAV that one source rounds and the other states in full: the cell shows each.

**Recent Activity** carries the fund's calls and distributions from the lookback window (Step 1) and, after them, any upcoming call for that fund (Step 2), marked upcoming with its amount and due date. The flags in Step 4 cite these rows, so a call that is only mentioned elsewhere leaves the cash flag with no row to point at.

A cell with no figure says which of two things is true, and never guesses:

- **"not available"**: a platform answered and does not hold the field, or did not state it when asked. A line under the table names each such field for that fund with the platform's reason, in the platform's own words where the read quotes them.
- **"— pending [source]"**: nothing has answered for the figure yet, and [source] names what would supply it: a platform not yet connected, a `PARTIAL` read, a call that returned an error from the platform, or a fund document or the advisor where Step 1 looks there.

An error is not an answer about the field, since it says nothing about whether the platform holds it. A field that an error kept a read from returning is therefore "— pending [source]" in an `OK` read as much as in a `PARTIAL` one, even where the read marked it "not available", and the line under the table quotes the error in the platform's own words. This error rule applies only to a field no answer covered. A field a source already answered without, including one a prose source's first answer did not state, stays "not available" even if a follow-up call about it errors or is refused, so no field gets both markers.

What the reads returned decides between the two markers, not who could still supply the field: a field a read answered without is "not available" even where Step 1 also looks to a document or the advisor for it, and its line under the table says where it can still come from. The metrics table below uses the same two markers.
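
The choice between the two markers can be sketched as a small function. This is a minimal sketch, assuming one field from one platform and a list of what each call about that field actually produced; `Outcome` and `empty_cell_marker` are hypothetical names, not part of any platform's API.

```python
from enum import Enum


class Outcome(Enum):
    """Hypothetical labels for what one call about the field produced."""
    ANSWERED_WITHOUT = "platform answered and did not hold or state the field"
    ERROR = "call errored or was refused"
    NOT_REACHED = "platform not connected, or a PARTIAL read did not cover the field"


def empty_cell_marker(outcomes: list[Outcome], source: str) -> str:
    """Return the marker for a cell that has no figure (hypothetical helper)."""
    # Any real answer settles the field, even if a follow-up call later failed.
    if Outcome.ANSWERED_WITHOUT in outcomes:
        return "not available"
    # Only errors, or nothing at all: the field is still waiting on `source`.
    return f"\u2014 pending {source}"  # \u2014 is the dash that opens the marker
```

The input records what happened on each call rather than the label the read attached, so a field the read called "not available" after an error goes in as `Outcome.ERROR` and comes out pending.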

**A zero is not the same as "not reported."** A figure that comes back empty or zero from a platform that doesn't carry it is "not available", never `$0` or `0%`: "$0 unfunded" tells an advisor the commitment is fully drawn, which is a different and possibly wrong statement. Put a zero in a cell only when the platform reports it as a real value for that field.
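
A minimal sketch of the zero rule for a dollar cell, assuming the platform did answer and that the read tells you whether a zero is a real value; `money_cell` and `zero_is_real` are hypothetical names.

```python
from decimal import Decimal
from typing import Optional


def money_cell(value: Optional[Decimal], zero_is_real: bool) -> str:
    """Render a dollar figure from a platform that answered (hypothetical helper).

    Assumption: `zero_is_real` is True only when the platform reports zero
    as an actual value for this field.
    """
    if value is None:
        return "not available"
    if value == 0 and not zero_is_real:
        # A placeholder zero must never read as "fully drawn".
        return "not available"
    # Thousands separators only; the figure itself is not rounded.
    return f"${value:,}"
```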

**A figure under another metric is not a substitute for the column's.** When a read returns a figure under a different name than the column's (an estimated position value where the column is NAV, a purchase amount where it is Commitment), show it on that fund's line under the table, under the platform's own name for it and with the date the platform gives it, never in the NAV or Commitment column, which stays "not available". That date belongs to that figure, whatever the platform calls it: a "NAV Date" beside an estimated position value dates that value, and is neither a NAV's as-of date nor the row's As-of Date.
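
One way to picture the routing is sketched here, assuming a figure fills the column only when the platform's name for it matches the column's name (a simplification), and that the input is what one platform returned for that column. `Figure` and `place` are hypothetical names.

```python
from dataclasses import dataclass
from datetime import date
from typing import Optional


@dataclass(frozen=True)
class Figure:
    """Hypothetical shape for one figure a read returned."""
    name: str               # the platform's own name for the metric
    value: str              # the figure as the read stated it
    dated: Optional[date]   # the date the platform gave for this figure


def place(column: str, figures: list[Figure]) -> tuple[str, Optional[date], list[str]]:
    """Return (cell text, the cell's as-of date, notes for the line under the table)."""
    cell, as_of, notes = "not available", None, []
    for fig in figures:
        # Assumption: a case-insensitive name match means "same metric".
        if fig.name.casefold() == column.casefold():
            cell, as_of = fig.value, fig.dated
        else:
            # A different metric keeps its own name and date, off the column.
            when = f", dated {fig.dated.isoformat()}" if fig.dated else ""
            notes.append(f"{fig.name}: {fig.value}{when}")
    return cell, as_of, notes
```

An estimated position value offered for the NAV column leaves the cell "not available" with no as-of date, and its own date travels with it into the note.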

**An empty result is an answer, not a gap to fill.** If no positions come back (a read's `NOTHING FOUND`), don't build the table: say "no alts positions found for [client] in [platform]" and name what the read searched, so the advisor can tell a real absence from a bad search. Never assemble an illustrative table in its place. An empty result may mean the client holds nothing or that the advisor isn't entitled to see that book; don't assert which, and suggest they confirm entitlements if they expected positions.

Put performance metrics in a **second table** rather than widening the position table past readability: one row per fund and a column for each of IRR, TVPI, DPI and RVPI, with the marker Step 3 gives in any cell the source didn't return. Say in a line above it that these are the platform's own computed figures, as of the report date, and whether they are net or gross. Where no fund has any of the four, leave the table out; each fund's line under the position table then names all four with the marker Step 3 gives and the platform's reason.
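
A minimal sketch of building or omitting that table, assuming the platform's figures arrive as already formatted strings and that each empty cell's marker has been decided beforehand; `metrics_table` and its two inputs are hypothetical.

```python
from typing import Optional

METRICS = ("IRR", "TVPI", "DPI", "RVPI")


def metrics_table(
    figures: dict[str, dict[str, str]],      # fund -> metric -> platform's figure
    markers: dict[tuple[str, str], str],     # (fund, metric) -> marker for an empty cell
) -> Optional[str]:
    """Return the markdown table, or None when no fund has any of the four metrics."""
    if not any(got.get(m) for got in figures.values() for m in METRICS):
        return None  # the lines under the position table carry the markers instead
    lines = [
        "| Fund | " + " | ".join(METRICS) + " |",
        "|" + "---|" * (len(METRICS) + 1),
    ]
    for fund, got in figures.items():
        # Direct indexing: a missing marker raises KeyError instead of being guessed.
        cells = [got.get(m) or markers[(fund, m)] for m in METRICS]
        lines.append(f"| {fund} | " + " | ".join(cells) + " |")
    return "\n".join(lines)
```

Nothing here computes a metric; the figures pass through exactly as the platform stated them.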

**Naming rows:** iCapital may identify a position only by an internal product id, without fund name, manager, or strategy. Don't infer any of them from the id, a prior brief, or knowledge of the manager. If Addepar is connected, use the fund name, strategy, and vintage year it returns and attribute them to Addepar. Otherwise label the row with the identifier given, say the name isn't available, and offer to take it from the advisor or an uploaded statement; a wrong fund name on a meeting document is worse than a missing one.
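
The fallback order for the row label can be sketched as follows, assuming the Addepar position has already been matched to the iCapital one (Step 1); `row_label`, its parameters, and the label wording are hypothetical.

```python
from typing import Optional


def row_label(
    product_id: str,
    icapital_name: Optional[str] = None,
    addepar_name: Optional[str] = None,  # assumption: name from an already matched position
) -> tuple[str, bool]:
    """Return (row label, whether to offer taking the name from the advisor)."""
    if icapital_name:
        return icapital_name, False
    if addepar_name:
        # The name is attributed to the platform that supplied it.
        return f"{addepar_name} (per Addepar)", False
    # No platform named the fund: show the id as given and never infer a name from it.
    return f"{product_id} (name not available)", True
```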

## Step 4: Flags

Surface what needs the advisor's attention. The flags, not the tables above, are the point of the brief:

- **Cash needed for upcoming calls**: any known or expected near-term capital calls vs. the household's current cash balance. This is where upcoming calls (Step 2) are weighed against cash, so do the comparison here and show it. Flag if the calls would draw cash below a reasonable buffer. If the advisor hasn't given a threshold, the flag is still made: state the buffer you assumed, as a figure, measure the calls against it, and ask for their threshold in the close. A missing threshold never means the flag is skipped or made against no buffer.
- **Alts % vs. target**: alts as a share of household AUM against the IPS target, flagging meaningful drift in either direction. Say which basis you used (NAV alone, or NAV plus unfunded). Unless the advisor has already said which the firm uses, ask in the brief's close (Step 6) whether the firm counts unfunded commitment toward the target, because it materially changes the answer. Prefer a platform-reported allocation percentage over one you compute, and note where the target itself came from (see Step 2).
- **Concentration**: any single manager, strategy, or vintage year that's an outsized share of the alts book.
- **Unfunded concentration**: which fund holds the largest share of remaining unfunded commitment. It is the likeliest source of the next call, and the one to watch against cash.
- **Stale as-of data**: private-fund NAVs typically lag a full quarter. Flag any position whose as-of date is older than ~100 days, so the advisor knows the number isn't current and doesn't read it as a sign that nothing changed.
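
The arithmetic behind four of these flags can be sketched as below. It is a minimal sketch: the function names are hypothetical, it assumes household AUM stays the denominator on both allocation bases, and the computed share is only a fallback for when no platform reports one.

```python
from datetime import date
from decimal import Decimal

STALE_AFTER_DAYS = 100  # the "~100 days" rule of thumb


def cash_after_calls(cash: Decimal, calls: list[Decimal], buffer: Decimal) -> tuple[Decimal, bool]:
    """Return (cash left after the calls, whether that falls below the buffer)."""
    left = cash - sum(calls, Decimal(0))
    return left, left < buffer


def alts_pct(nav: Decimal, unfunded: Decimal, aum: Decimal, count_unfunded: bool) -> Decimal:
    """Alts as a percent of household AUM (assumption: same denominator on both bases)."""
    exposure = nav + unfunded if count_unfunded else nav
    return exposure / aum * 100


def largest_unfunded(unfunded: dict[str, Decimal]) -> tuple[str, Decimal]:
    """Return the fund with the most unfunded commitment and its percent share.

    Assumption: total unfunded is greater than zero.
    """
    fund = max(unfunded, key=lambda name: unfunded[name])
    return fund, unfunded[fund] / sum(unfunded.values(), Decimal(0)) * 100


def is_stale(as_of: date, today: date) -> bool:
    """True when the as-of date is more than STALE_AFTER_DAYS old."""
    return (today - as_of).days > STALE_AFTER_DAYS
```

With hypothetical figures of $10,000,000 AUM, $1,200,000 NAV and $500,000 unfunded, alts are 12% on NAV alone and 17% on NAV plus unfunded. Against a 15% target the household is under on one basis and over on the other, which is why the basis is stated and the question is asked.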

If a flag can't be evaluated because its input is missing (no IPS target, no cash balance, no as-of date), **name the flag and say what's missing** rather than dropping it from the list. A flag that silently disappears reads as "nothing to worry about here," which is not the same as "this couldn't be checked."
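
A minimal sketch of keeping every flag on the list, assuming the input each flag needs is as mapped in `REQUIRED`; that mapping, `flag_lines`, and the "not checked" wording are hypothetical.

```python
from typing import Any, Callable

# Assumption: the inputs each flag needs. The cash-buffer threshold is left out
# on purpose, because a missing threshold is replaced by a stated assumed buffer.
REQUIRED = {
    "Cash needed for upcoming calls": ("upcoming calls", "cash balance"),
    "Alts % vs. target": ("alts share", "IPS target"),
    "Concentration": ("positions",),
    "Unfunded concentration": ("unfunded amounts",),
    "Stale as-of data": ("as-of dates",),
}


def flag_lines(inputs: dict[str, Any], evaluate: Callable[[str], str]) -> list[str]:
    """Return one line per flag; a flag with a missing input says what is missing."""
    lines = []
    for flag, needs in REQUIRED.items():
        # `is None` so that a real zero (for example, $0 cash) counts as present.
        missing = [name for name in needs if inputs.get(name) is None]
        text = f"not checked, missing {', '.join(missing)}" if missing else evaluate(flag)
        lines.append(f"- **{flag}**: {text}")
    return lines
```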

## Step 5: A Platform's Disclaimer Is a Link, Never Its Text

**No platform's disclaimer, terms or disclosure text goes in the brief**, whether quoted, paraphrased or summarized. No read is asked for it either, so a dispatch's schema never names one. The same holds for the disclosure pages of a statement or export the advisor hands over. A platform's terms are its own and change when it chooses, so the brief points to them rather than keeping a copy that can go out of date. Where a read returned a link to its platform's own disclaimer or terms page, that link goes whole into the platform's entry in the Sources line (Step 6); where none did, the brief says nothing about that platform's disclaimer. Never write disclaimer text yourself, and never carry wording forward from another brief.
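
One platform's entry in the Sources line can be sketched like this. The layout of the entry, the name `sources_entry`, and its parameters are assumptions; the point is that it accepts links and has no input for disclaimer text.

```python
from typing import Optional, Sequence


def sources_entry(
    platform: str,
    status: str,
    links: Sequence[str] = (),              # links the read returned under `sources:`
    disclaimer_link: Optional[str] = None,  # only if the read returned one
) -> str:
    """Build one platform's Sources entry (hypothetical layout)."""
    carried = list(links)  # each link is kept whole, whatever the status was
    if disclaimer_link and disclaimer_link not in carried:
        carried.append(disclaimer_link)
    entry = f"{platform}: `{status}`"
    # With no links at all, the entry says nothing about a disclaimer.
    return f"{entry} ({', '.join(carried)})" if carried else entry
```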

A figure's own qualifiers are not disclaimers: an as-of date, an "estimate" or "approximately", or the name a platform gives a metric stays with its figure, as Data Gathering says.

## Step 6: Output

Write the brief to a markdown file first. If the file you are about to write is already in the working folder, ask the advisor whether to replace it before you write, and never overwrite it without their say-so. The brief carries client data, so it holds what this review needs and nothing more:

- A meeting-ready brief opening with an **Executive Summary**: two or three sentences on the household's alts picture, in plain English, including how it sits against the IPS target. This is the same summary the chat reply opens with, not a second one written for chat, and it goes above the analysis rather than after it. Where a read returned nothing or the target is unknown, the summary says so instead of describing a picture the brief doesn't hold.
- Then the position table, then the flags. The flags cite rows in the table, so the table belongs above them. Give the flags their own heading so an advisor short on time can go straight to them.
- Cite the source platform for the alts data (iCapital, Addepar, CAIS, or more than one), naming which one each figure came from when the book spans more than one (Step 1). Give a **Sources** line above the position table naming each platform read (the five, and any the advisor named) with one of the three entries below. A platform's disclaimer appears only as the link Step 5 describes, in that platform's entry.
  - The status its read returned (`OK`, `NOT CONNECTED`, `NOTHING FOUND`, `PARTIAL`).
  - For a read you finished inline, that you read it yourself and why.
  - For a liquid platform the advisor didn't name as book of record, "not read — [system] is the book of record".
- **Where a source said where its answer came from, the brief keeps it**, so the advisor, or anyone reviewing the brief, can check a figure against the platform that gave it.
  - A citation a read returned after a value stays beside that figure, or in a numbered note under the table that the figure points to, and is never moved to another figure or dropped. It always names the platform it came from and keeps its citation id and page, so a reader can tell which system to check the figure against, and where: carry it in the form the read gave it, add the platform's name where that form lacks it, and shorten nothing in it but the document's name.
  - Each link a read returned under `sources:` goes whole into that platform's entry in the Sources line, after its status, whatever the status was. That entry is the brief's one place for the link: never a list of links of its own, under the table or anywhere else.
  - When the advisor asks to see the source behind a citation a read returned, list `${CLAUDE_PLUGIN_ROOT}/providers/`, and if it holds a folder named for that platform, read every file in it and follow what it says about showing a cited source. That is the advisor's request, not a read, and adds nothing to the brief. With no such folder, or nothing in it about showing a source, say you can't open the source from here, and give the citation and the link as the brief carries them.
- Then a short **For the advisor** section naming every question the brief was written around rather than waiting on. Ask each as a question the advisor can answer in a word, not as a default you've noted ("I'll use trailing 12 months unless you say otherwise" states a choice; "Is trailing 12 months the right window, or is there a prior brief to measure from?" asks one). These are asked here, in the file, and again in the chat, never in the chat instead of the file:
  - Which lookback window to use, if you defaulted to trailing 12 months (Step 1).
  - Whether the firm counts unfunded commitment toward the target (Step 4).
  - Their cash-buffer threshold, if you assumed one (Step 4).
  - Whether two positions Step 1 could not match are the same fund.
  - Whether the household holds anything on a platform whose read came back `NOT CONNECTED` while another read for the same step answered, and if so, that an upload or a paste adds it (Data Gathering).
  - Anything a "— pending [source]" cell is waiting for, or a "not available" one could still take from the advisor or a document (Step 3).
- If the advisor asked for the whole household picture rather than just the alts sleeve, or the request reads that way, say in the brief that this covers alts only and point at **/portfolio-rebalance-review** for the full multi-asset drift review and rebalance prep.
- If any part of this brief will be shared with the client directly, recommend running it through **/compliance** first: this skill produces an advisor-facing prep document, not pre-cleared client communication.
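
The section order and the no-overwrite rule can be sketched together. This assumes each section is already rendered as markdown, and it leaves out the metrics table; `ORDER`, the section keys, and `write_brief` are hypothetical.

```python
from pathlib import Path

# Hypothetical keys.
ORDER = ("summary", "sources", "positions", "flags", "for_the_advisor")


def write_brief(path: Path, sections: dict[str, str], replace_approved: bool = False) -> bool:
    """Write the brief; return False if the file exists and replacing wasn't approved."""
    body = "\n\n".join(sections[key] for key in ORDER if sections.get(key)) + "\n"
    # Mode "x" creates the file and fails if it already exists; "w" overwrites.
    mode = "w" if replace_approved else "x"
    try:
        with path.open(mode, encoding="utf-8") as handle:
            handle.write(body)
    except FileExistsError:
        return False  # nothing was written: ask the advisor first
    return True
```

A `False` return is the cue to ask; only the advisor's yes justifies calling again with `replace_approved=True`.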

**Summary-First Convention:** the chat reply after the file **opens with the same Executive Summary that opens the brief** (the same sentences, not a second summary written for chat) and then goes straight to the close. The position table and the flags stay in the file; don't walk the advisor through what they can read.

That close is one short set, with nothing between its parts:

- **Two to four directions to go deeper.**
- The **format question**: would they like the brief converted to .docx or .pdf? Create either only if they ask (markdown is the first-pass deliverable; heavy formats are materially slower).
- The **For the advisor** questions from the file, asked again here.

**Where a same-date conflict is open** (Step 1), its blocking question comes first, before that set, and the format question waits for the answer: a draft is not converted to .docx or .pdf.

**Only offer directions this run can actually deliver:** a fund-level look is a direction only into positions a platform actually returned, and a sleeve whose reads came back empty or `NOT CONNECTED` is not something waiting to be shown. **Where no read returned positions at all, the set is shorter rather than padded:** the close offers the manual fallback the Connector Placeholder Convention already owes (upload a statement or export, paste position details), and that fallback stands in for the directions rather than sitting beside them. Two directions is a floor for a run that produced something, never a quota met by naming a direction that leads nowhere.
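
A minimal sketch of how the close is assembled, assuming `directions` already holds only directions this run can deliver; `chat_close`, its parameters, and the two fixed sentences are hypothetical wording.

```python
from typing import Optional

# Hypothetical wording for the two fixed items.
FORMAT_QUESTION = "Would you like this converted to .docx or .pdf?"
MANUAL_FALLBACK = "You can upload a statement or export, or paste position details."


def chat_close(
    directions: list[str],
    advisor_questions: list[str],
    positions_returned: bool,
    conflict_question: Optional[str] = None,
) -> list[str]:
    """Return the items of the close, in order."""
    parts = []
    if conflict_question:
        parts.append(conflict_question)  # the blocking question leads
    if positions_returned:
        parts.extend(directions[:4])  # capped at four, never padded
    else:
        parts.append(MANUAL_FALLBACK)  # replaces the directions entirely
    if not conflict_question:
        parts.append(FORMAT_QUESTION)  # a draft is not offered for conversion
    parts.extend(advisor_questions)
    return parts
```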

## Out of Scope

- **No fund recommendations.** This skill reports what's on platform and flags what needs attention — it does not suggest adding, dropping, or replacing a fund or manager.
- **No NAV/IRR forecasting or projections.** Report only actuals as the source platform reports them. Never estimate future NAV, project IRR, or make any other forward-looking estimate.
- **No allocation simulations.** Questions like "what if we added 10% private equity?" are out of scope — say that scenario modeling is outside this brief.
- **No recalculated or hypothetical performance.** "Recalculate IRR assuming a higher exit multiple," "what will NAV be next quarter," and similar are out of scope — the metrics are the platform's computed figures, and re-deriving them under different assumptions produces a number no system will stand behind. Say so plainly and offer what the record does show.
- **No transactions.** This skill never initiates a subscription, capital call funding, or redemption — those go through the advisor's normal workflow on their alts platform (for example CAIS or iCapital).

## Important Notes

A summary; each rule is stated in the step it governs.

- Never fabricate commitment amounts, NAVs, call/distribution history, fund names, or performance metrics. Missing data is "not available" or "— pending [source]", never a guess (Steps 1 and 3).
- **A zero is not the same as "not reported"** (Step 3).
- **An empty result is an answer, not a gap to fill** (Step 3).
- This skill covers the alts sleeve specifically. A full multi-asset-class drift review and rebalance prep is **portfolio-rebalance-review** (`/portfolio-rebalance-review`); point at it in the brief whenever the advisor wants the whole household picture rather than just alts (Step 6).
- **Lead the chat response with the brief's Executive Summary**, then offer two to four directions this run can actually deliver (fewer, or none, where no read returned positions). The position table and the flags stay in the file (Step 6).
- Treat client data as confidential; only include what's needed for this review (Step 6).
